# Excel Demo

> ⚠️ **IMPORTANT**: This is a demo application by Anthropic. It is intended for local development only and should NOT be deployed to production or used at scale.

A desktop demo application, powered by Claude and the [Claude Agent SDK](https://platform.claude.com/docs/en/agent-sdk), that creates, analyzes, and edits spreadsheets with AI assistance.

## What This Demo Shows

This Electron-based desktop application demonstrates how to:
- Create Excel spreadsheets with formulas, formatting, and multiple sheets
- Analyze and manipulate existing spreadsheet data
- Use Claude to help organize data and design spreadsheets
- Generate complex spreadsheet structures with Python scripts
- Integrate the Claude Agent SDK with desktop applications
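
To give a feel for what a script-generated, multi-sheet workbook involves, here is a minimal sketch using openpyxl. It is not one of the demo's own scripts: the helper `build_log_workbook`, the sheet names, the columns, the sample rows, and the output filename are all hypothetical.

```python
from openpyxl import Workbook
from openpyxl.styles import Font, PatternFill


def build_log_workbook(entries):
    """Hypothetical helper: a data sheet plus a formula-driven summary sheet."""
    wb = Workbook()
    log = wb.active
    log.title = "Log"  # assumed sheet name
    log.append(["Date", "Activity", "Minutes"])  # assumed columns

    # Style the header row: bold white text on a solid blue fill.
    for cell in log[1]:
        cell.font = Font(bold=True, color="FFFFFF")
        cell.fill = PatternFill(fill_type="solid", start_color="4472C4")

    for entry in entries:
        log.append(list(entry))

    # The summary holds formulas that reference the Log sheet,
    # so the totals update when the logged values are edited.
    last_row = max(log.max_row, 2)
    summary = wb.create_sheet("Summary")  # assumed sheet name
    summary.append(["Metric", "Value"])
    summary.append(["Sessions", f"=COUNT(Log!C2:C{last_row})"])
    summary.append(["Total minutes", f"=SUM(Log!C2:C{last_row})"])
    return wb


if __name__ == "__main__":
    # Placeholder rows and filename, for illustration only.
    sample = [("2024-01-01", "Run", 30), ("2024-01-02", "Swim", 45)]
    build_log_workbook(sample).save("example_log.xlsx")
```

Writing formulas instead of precomputed numbers keeps the workbook live when someone later edits it in a spreadsheet application.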

### Example Use Cases

The `agent/` directory contains Python examples, including:
- **Workout Tracker**: A fitness log with automatic summary statistics and multiple sheets
- **Budget Tracker**: Financial tracking with formulas and data validation
- **Custom Spreadsheet Generation**: Styling, borders, and conditional formatting
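
The sketch below shows one way that formulas, data validation, borders, and conditional formatting could be combined in a budget sheet with openpyxl. The helper `build_budget_workbook`, the category list, and the column layout are assumptions for illustration and may differ from `create_budget_tracker.py`.

```python
from openpyxl import Workbook
from openpyxl.formatting.rule import CellIsRule
from openpyxl.styles import Border, PatternFill, Side
from openpyxl.worksheet.datavalidation import DataValidation

CATEGORIES = ["Rent", "Food", "Transport"]  # assumed categories


def build_budget_workbook(rows):
    """Hypothetical helper: rows are (category, planned, actual) tuples."""
    wb = Workbook()
    ws = wb.active
    ws.title = "Budget"  # assumed sheet name
    ws.append(["Category", "Planned", "Actual", "Remaining"])  # assumed columns

    # Column D is a per-row formula: planned minus actual.
    for r, (category, planned, actual) in enumerate(rows, start=2):
        ws.append([category, planned, actual, f"=B{r}-C{r}"])
    last_row = max(ws.max_row, 2)

    # Data validation: a dropdown that rejects values outside CATEGORIES.
    dropdown = DataValidation(
        type="list",
        formula1='"' + ",".join(CATEGORIES) + '"',
        allow_blank=True,
        showErrorMessage=True,
    )
    ws.add_data_validation(dropdown)
    dropdown.add(f"A2:A{last_row}")

    # Conditional formatting: shade Remaining red when it drops below zero.
    red = PatternFill(fill_type="solid", start_color="FFC7CE", end_color="FFC7CE")
    ws.conditional_formatting.add(
        f"D2:D{last_row}",
        CellIsRule(operator="lessThan", formula=["0"], fill=red),
    )

    # Thin borders around every cell in the table.
    thin = Side(style="thin")
    for row in ws.iter_rows(min_row=1, max_row=last_row, max_col=4):
        for cell in row:
            cell.border = Border(left=thin, right=thin, top=thin, bottom=thin)
    return wb
```

For example, `build_budget_workbook([("Rent", 1000, 1000), ("Food", 300, 350)]).save("example_budget.xlsx")` would highlight the overspent Food row once the file is opened in a spreadsheet application.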

## Prerequisites

- [Node.js 18+](https://nodejs.org) or [Bun](https://bun.sh)
- An Anthropic API key ([get one here](https://console.anthropic.com))
- Python 3.9+ (for the Python agent examples)
- LibreOffice (optional, for formula recalculation)
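
A quick way to see which of these are already in place is a small check like the sketch below. It is not part of the repository: `check_prerequisites` is a hypothetical helper, and it assumes the usual executable names (`node`, `bun`, `soffice`, `libreoffice`) are on your `PATH`. It only detects that Node.js is present and does not verify the version.

```python
import os
import shutil
import sys


def check_prerequisites(env=os.environ, which=shutil.which):
    """Hypothetical helper: map each prerequisite to True (found) or False."""
    return {
        # Assumed executable names; the Node.js version is not checked.
        "Node.js or Bun": bool(which("node") or which("bun")),
        "ANTHROPIC_API_KEY": bool(env.get("ANTHROPIC_API_KEY")),
        # Checks the interpreter that is running this script.
        "Python 3.9+": sys.version_info >= (3, 9),
        # Assumed executable names for LibreOffice.
        "LibreOffice (optional)": bool(which("soffice") or which("libreoffice")),
    }


if __name__ == "__main__":
    for name, found in check_prerequisites().items():
        print(f"{'ok' if found else 'missing'}: {name}")
```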

## Installation

1. Clone the repository:
   ```bash
   git clone https://github.com/anthropics/sdk-demos.git
   cd sdk-demos/excel-demo
   ```

2. Install dependencies:
   ```bash
   npm install
   # or bun install
   ```

3. Configure your Anthropic API key in one of two ways:
   - Set the `ANTHROPIC_API_KEY` environment variable
   - Enter the key when the application prompts you on first run

4. Run the Electron application:
   ```bash
   npm start
   # or bun start
   ```

## Working with Python Examples

The `agent/` directory contains Python scripts that demonstrate spreadsheet generation.

### Set Up the Python Environment

```bash
cd agent
python -m venv .venv
source .venv/bin/activate  # On Windows: .venv\Scripts\activate
pip install -r requirements.txt
```

### Run Example Scripts

```bash
# Create a workout tracker
python create_workout_tracker.py

# Create a budget tracker
python create_budget_tracker.py
```

See [agent/README.md](./agent/README.md) for details on the Excel agent's setup and capabilities.
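
openpyxl writes formulas but does not evaluate them, which is where the optional LibreOffice dependency can help. The sketch below re-saves a generated workbook through headless LibreOffice so that computed values are stored in the file. It is one possible approach, not necessarily the one the agent uses; the helpers `build_recalc_command` and `recalculate`, the `recalculated` output directory, and the executable names are assumptions.

```python
import shutil
import subprocess
from pathlib import Path


def build_recalc_command(soffice, workbook, outdir):
    """Hypothetical helper: command that re-saves a workbook as .xlsx, headless."""
    return [
        soffice, "--headless",
        "--convert-to", "xlsx",
        "--outdir", str(outdir),
        str(workbook),
    ]


def recalculate(workbook, outdir="recalculated"):  # assumed output directory
    """Hypothetical helper: return the path of the re-saved .xlsx copy."""
    # Assumed executable names; they vary by platform and install method.
    soffice = shutil.which("soffice") or shutil.which("libreoffice")
    if soffice is None:
        raise RuntimeError("LibreOffice was not found on PATH")
    subprocess.run(build_recalc_command(soffice, workbook, outdir), check=True)
    # The converted file keeps the input's base name with an .xlsx extension.
    return Path(outdir) / f"{Path(workbook).stem}.xlsx"
```

Writing to a separate directory leaves the original file untouched. The copy can then be read with `openpyxl.load_workbook(path, data_only=True)` to get values instead of formula strings.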

## Features

- **AI-Powered Spreadsheet Generation**: Let Claude create complex spreadsheets based on your requirements
- **Formula Management**: Work with Excel formulas, calculations, and automatic recalculation
- **Professional Styling**: Generate spreadsheets with headers, colors, borders, and formatting
- **Multi-Sheet Workbooks**: Create workbooks with multiple related sheets
- **Data Analysis**: Analyze existing spreadsheets and extract insights
- **Desktop Integration**: Native desktop application built with Electron
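
As a rough illustration of the data analysis feature, the sketch below reads an existing workbook with openpyxl and summarizes each numeric column. `summarize_numeric_columns` is a hypothetical helper rather than part of the demo, and it assumes that row 1 of every sheet holds the column headers.

```python
from openpyxl import load_workbook


def summarize_numeric_columns(source):
    """Hypothetical helper: count, total, and mean per (sheet, header) pair."""
    # data_only=True returns the values last stored for formula cells
    # (None if the file was never calculated by a spreadsheet application).
    wb = load_workbook(source, data_only=True)
    report = {}
    for ws in wb.worksheets:
        # Assumption: the first row of each sheet contains the headers.
        for header, *values in ws.iter_cols(values_only=True):
            # bool is a subclass of int, so exclude it explicitly.
            numbers = [
                v for v in values
                if isinstance(v, (int, float)) and not isinstance(v, bool)
            ]
            if numbers:
                report[(ws.title, header)] = {
                    "count": len(numbers),
                    "total": sum(numbers),
                    "mean": sum(numbers) / len(numbers),
                }
    return report
```

Columns with no numeric values are skipped, and so are formula columns that have no stored results yet.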

## Project Structure

```
excel-demo/
├── agent/              # Python examples and Excel agent setup
│   ├── create_workout_tracker.py
│   ├── create_budget_tracker.py
│   ├── requirements.txt
│   └── README.md       # Excel agent documentation
├── src/
│   ├── main/           # Electron main process
│   └── renderer/       # React UI components
└── package.json
```

## Resources

- [Claude Agent SDK Documentation](https://platform.claude.com/docs/en/agent-sdk)
- [Electron Documentation](https://www.electronjs.org/docs/latest/)
- [openpyxl Documentation](https://openpyxl.readthedocs.io/) (the Python spreadsheet library used by this demo)

## Support

This demo application is provided as-is. For help, use the resource that matches your topic:
- **Claude Agent SDK**: [SDK Documentation](https://platform.claude.com/docs/en/agent-sdk)
- **Demo Issues**: [GitHub Issues](https://github.com/anthropics/sdk-demos/issues)
- **API Questions**: [Anthropic Support](https://support.anthropic.com)

## License

MIT. This is sample code for demonstration purposes.

---

Built by Anthropic to demonstrate the [Claude Agent SDK](https://github.com/anthropics/claude-code-sdk)
